Welcome to Claude Academy
Learn to use AI safely, effectively, and with intention. Free courses, tutorials, and use cases from Anthropic’s education team.
Go deeper with Claude
Claude
Your thinking partner for big ambitions: work through a problem, pressure-test a draft, or make sense of a dataset in conversation.
Claude Cowork
Hand off work you can steer from anywhere. Brief Claude on a task, step away, and come back to results you can trust.
Claude Code
Build software with Claude. Plan, write, debug, and ship wherever you code.
Claude Tag
For work that belongs to the team. Tag Claude in Slack, delegate in the open, and keep everyone in the loop.
Claude Platform
Build Claude into your products. Go from first call to production with the API, Claude Console, and the Model Context Protocol (MCP).
Develop AI Fluency
Mindsets and mental models that hold up as models and features change
AI Fluency: Framework and foundations
Learn to collaborate with AI effectively, efficiently, ethically, and safely using the 4D framework: Delegation, Description, Discernment, and Diligence.
AI capabilities and limitations
Build an accurate mental model of what large language models can and cannot do: next-token prediction, knowledge, working memory, steerability, and context limits.
Building effective human-agent teams (beta)
Explore the benefits of moving from single-player AI (one person working with an agent) to multiplayer AI (people and agents working as a team), and learn how to prepare your team for the shift.